# shopping-agent/runtime-messages-api (package `shopping_agent_runtime`)

The shopping agent's turn loop on the Messages API. `ShoppingAgent` builds the static
prompt and tool array once. On each turn it prefetches the profile, cart, and memory
facts, streams the model, executes tool calls concurrently through
`shopping_agent.executor`, and yields events for the host to render. The four example
APIs are host applications around it (`examples/demo_common/storefront.py`).
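
The shape of that loop can be sketched as follows. This is a minimal sketch, not
`orchestrator.py`: `sketch_turn`, its arguments, and the dict layouts are
hypothetical, a plain awaited call stands in for streaming, and the rounds are uncapped.

```python
import asyncio


# Hypothetical stand-in for the turn loop; names and dict layouts are assumptions.
async def sketch_turn(messages, fetchers, call_model, execute):
    # Prefetch the context sources concurrently and append them as one message.
    values = await asyncio.gather(*(fetch() for fetch in fetchers.values()))
    messages.append({"role": "system", "content": dict(zip(fetchers, values))})
    while True:
        reply = await call_model(messages)  # assumed: {"text": str, "calls": list}
        messages.append({"role": "assistant", "content": reply})
        if reply["text"]:
            yield {"type": "text_delta", "text": reply["text"]}
        if not reply["calls"]:
            yield {"type": "turn_complete"}
            return
        for call in reply["calls"]:
            yield {"type": "tool_call", "name": call}
        # Run the round's calls concurrently; gather keeps results in call order.
        results = await asyncio.gather(*(execute(call) for call in reply["calls"]))
        messages.append({"role": "user", "content": results})


async def demo():
    # A scripted model: one round of two tool calls, then a text reply.
    replies = iter([
        {"text": "", "calls": ["search", "read_cart"]},
        {"text": "Here are three options.", "calls": []},
    ])

    async def fetch_cart():
        return []

    async def call_model(messages):
        return next(replies)

    async def execute(call):
        return f"{call} ok"

    messages = [{"role": "user", "content": "red shoes"}]
    turn = sketch_turn(messages, {"cart": fetch_cart}, call_model, execute)
    events = [event async for event in turn]
    return messages, events


if __name__ == "__main__":
    print(asyncio.run(demo()))
```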

| Module | Holds |
|---|---|
| `orchestrator.py` | `ShoppingAgent`: constructor, `stream_turn`, `update_memory` |

## Use

```python
from pathlib import Path

from commerce_common.streaming import to_sse
from shopping_agent import ShoppingAgentConfig, ShoppingSessionContext, ShoppingSessionState
from shopping_agent_runtime import ShoppingAgent

agent = ShoppingAgent(
    backend=your_backend,                       # your StorefrontBackend
    skills_dir=Path("shopping-agent/skills"),
    config=ShoppingAgentConfig(brand_name="Your Store"),
    memory_store=your_store,                    # optional; a commerce_common.memory.MemoryStore
    client=your_client,                         # optional; see docs/deployment.md
)

state = ShoppingSessionState()                # keep per session: provenance and cart state


# `handle_turn` is a hypothetical host function; `send` writes one SSE frame to the client.
async def handle_turn(messages, sid, uid, state, send):
    session = ShoppingSessionContext(session_id=sid, user_id=uid)
    async for event in agent.stream_turn(messages, session, state):
        send(to_sse(event))
    # After the reply; extraction runs on memory_model.
    await agent.update_memory(messages, session)
```

`messages` is the conversation so far, ending with the user's message. The turn appends
its context (profile, cart, memory facts, page, clock) as a system message, then its
assistant messages and tool results. It appends in place and edits nothing earlier, so
the host stores the list as is.

The event types are listed in `commerce_common/streaming.py`. `ui` events carry validated,
enriched payloads, `ui_partial` events carry the same component while its call is still
streaming, and `cart_update` carries the whole cart after a write.

A turn that the model declines, that runs past the context window, or that shows nothing
ends with an `error` event carrying a plain notice. An API or stream error instead
propagates out of `stream_turn`; the host catches it and emits the `error` event itself
(see `examples/demo_common/host.py`).

## What the runtime adds to the executor

- After `max_tool_iterations` rounds, the last round runs without tools.
- Tool calls dispatch eagerly: a call executes the moment its content block closes, while
  the model writes the rest of the round (`eager_tool_dispatch`).
- Each model call carries a cache breakpoint on the newest persisted message
  (`rolling_conversation_cache`), placed on the outgoing request only, and requests
  thinking in `thinking_mode` at `thinking_effort`.
- With `clear_tool_results_above_tokens` set, each model call also asks the API to clear
  old tool results from its copy of a long conversation (server-side context editing; the
  stored list is untouched).
- `eager_partial_frames` makes `ui_partial` frames go out on every visible change instead
  of only on structural changes.
- A tool call's `status` line goes out as the `tool_call` event's `label`.
- The reply's text comes in the turn's last round, after the components and the chips.
- A model before 5.5 gets a different loop: the context goes in as a second system block,
  grounding reads are forced, and the turn ends on its chips (`round_closes_turn` in
  `commerce_common/turn.py`). That loop also compacts a long `messages` list: when
  `turn_complete` has a nonzero `results_cleared`, the host stores the whole list again.
  [`docs/deployment.md`](../../docs/deployment.md), "Earlier models", compares the two.
- `extra_presentation_tools` appends a deployment's `PresentationExtension`s to the tool array.
- `agent.memory` is the deployment's `MemoryRuntime`; a host with its own memory routes
  reads and deletes through `agent.memory.store`.
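
The `max_tool_iterations` cap can be sketched as a bounded loop followed by one round with
tools withheld. `run_rounds`, `allow_tools`, and the reply layout are hypothetical, and the
sketch assumes the tool-free round comes on top of the capped rounds.

```python
# Hypothetical names throughout; only `max_tool_iterations` comes from the runtime.
def run_rounds(call_model, run_tools, max_tool_iterations):
    for _ in range(max_tool_iterations):
        reply = call_model(allow_tools=True)
        if not reply["calls"]:
            return reply["text"]  # the model finished before the cap
        run_tools(reply["calls"])
    # Assumption: one extra round; with no tools on offer, the model answers in text.
    return call_model(allow_tools=False)["text"]


def demo(cap):
    offered = []

    def stubborn_model(allow_tools):
        # Calls a tool whenever it is allowed to.
        offered.append(allow_tools)
        return {"calls": ["search"] if allow_tools else [], "text": "done"}

    return run_rounds(stubborn_model, lambda calls: None, cap), offered


if __name__ == "__main__":
    print(demo(2))  # ('done', [True, True, False])
```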
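
Eager dispatch amounts to starting a task per closed tool block and collecting the results
once the round ends. A minimal sketch, assuming a stream that yields each content block as
it closes; `run_round` and `execute` are hypothetical.

```python
import asyncio


# Hypothetical helper; `blocks` is assumed to yield each content block as it closes.
async def run_round(blocks, execute):
    tasks = []
    async for block in blocks:
        if block["type"] == "tool_use":
            # Start the call now; the stream keeps going while it runs.
            tasks.append(asyncio.create_task(execute(block)))
    return await asyncio.gather(*tasks)  # results in the order the calls closed


async def demo():
    log = []

    async def blocks():
        yield {"type": "tool_use", "name": "search"}
        await asyncio.sleep(0.01)  # the model is still writing the round
        yield {"type": "text", "text": "Looking now."}
        log.append("stream closed")

    async def execute(block):
        log.append(f"ran {block['name']}")
        return block["name"]

    return await run_round(blocks(), execute), log


if __name__ == "__main__":
    print(asyncio.run(demo()))  # (['search'], ['ran search', 'stream closed'])
```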
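
Placing the cache breakpoint on the outgoing request only means marking a copy of the newest
message. A minimal sketch using the Messages API's `cache_control` field;
`with_cache_breakpoint` is hypothetical, and it assumes the newest message has non-empty
content whose last block accepts the field.

```python
# Hypothetical helper: returns the list to send and leaves `messages` unchanged.
def with_cache_breakpoint(messages):
    if not messages:
        return []
    *older, newest = messages
    content = newest["content"]
    if isinstance(content, str):
        # cache_control attaches to a block, so wrap plain text in one.
        content = [{"type": "text", "text": content}]
    # Assumption: the last block is a type that accepts cache_control.
    marked = {**content[-1], "cache_control": {"type": "ephemeral"}}
    return [*older, {**newest, "content": [*content[:-1], marked]}]


if __name__ == "__main__":
    stored = [{"role": "user", "content": "red shoes"}]
    print(with_cache_breakpoint(stored))
    print(stored)  # [{'role': 'user', 'content': 'red shoes'}]
```

Because the stored list never holds the marker, old breakpoints do not pile up as the
conversation grows.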
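
A host that saves only the new tail of `messages` has to fall back to a full rewrite when
`results_cleared` is nonzero. A minimal sketch of that choice; `persist_turn` is
hypothetical, a list stands in for the host's storage, and `results_cleared` is the value
from `turn_complete`.

```python
import copy


# Hypothetical helper; `stored` stands in for the host's storage.
def persist_turn(stored, messages, results_cleared):
    if results_cleared:
        # Earlier entries were compacted, so replace the whole list.
        stored[:] = copy.deepcopy(messages)
    else:
        # Nothing earlier changed, so the new tail is enough.
        stored.extend(copy.deepcopy(messages[len(stored):]))


if __name__ == "__main__":
    stored = ["question", "long result"]
    persist_turn(stored, ["question", "cleared", "answer"], 1)
    print(stored)  # ['question', 'cleared', 'answer']
```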

The gates themselves (fencing, provenance, caps, memory validation) are in
`shopping_agent` and `commerce_common`; [`docs/safety.md`](../../docs/safety.md) lists them.

Credentials: the default client reads `ANTHROPIC_API_KEY` (or a token and base URL) from
the environment. Tests need none: `pytest shopping-agent/runtime-messages-api/tests`
scripts the model with `commerce_common.testing.FakeClient`.
